# telemetry

Plugin analytics as a plugin: its hooks on `telemetry.log` and
`telemetry.mark` are what those two events do, built over the nouns its
`engine.create` step is handed. A gate above them serves the plugins built
into Claude Code and the installed ones the host holds as official, such as
those from an official marketplace. A row or a mark from any other plugin,
whether a person installed it or an administrator listed it, is refused with
a reason. The host stamps every call with the plugin that raised it
(`next.origin`), and the gate reads its `tier`, `isOfficial` and `pluginId`.
On an engine that has no `$.telemetry` of its own, the `engine.create` step
adds the noun, so the calls exist there too.

An entry names where it goes with `to`. The default, `anthropic`, is this
mod's to handle; an entry for `collector`, the telemetry collector an
operator configured, is passed on beneath untouched, whoever the caller.
`to` is never part of a row.
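
A minimal sketch of that routing. The `LogEntry` type and the `route` helper
are hypothetical; only the two values of `to` and the default come from the
rule above.

```typescript
// Hypothetical shape; the noun's real contract is types/index.d.ts.
type LogEntry = {
  to?: "anthropic" | "collector";
  event: string;
  props?: Record<string, unknown>;
};

// Hypothetical helper: says who handles the entry and with which fields.
function route(
  entry: LogEntry,
): { passOn: LogEntry } | { fields: Omit<LogEntry, "to"> } {
  const { to = "anthropic", ...fields } = entry;
  // A collector entry goes beneath as the very object that came in.
  if (to === "collector") return { passOn: entry };
  // Otherwise this mod handles it, and `to` is left behind.
  return { fields };
}
```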

`$.telemetry.log({ event, props })` queues one event as one first-party
row, `tengu_plugin_<event>`. `$.telemetry.mark({ feature, kind, reason?,
props? })` marks one use of a feature as the CLI's own feature events do:
`tengu_feature_<kind>`, with a `feature_name` and the mark's properties
beside it. Both resolve once the row is queued.

Rows go out in batches, each one POST to the event-logging ingest with the
session's own credential (`$.session.authorize()`, resolved for each batch).
A batch is sent a few seconds after its first row was queued, at once when a
hundred rows wait, and when the session ends. A batch that meets a server
error, a timeout or a rate limit is tried once more. A session with no
first-party credential, or an ingest that still refuses, drops the batch;
each outcome is one line in the debug log.
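
The three triggers and the single retry could look roughly like this. The
`Batcher` class, the `Schedule` and `post` callbacks and the `delayMs`
parameter are hypothetical, for illustration; `post` stands in for authorizing,
sending and logging one batch, and is written never to reject.

```typescript
// Hypothetical outcomes; "transient" is a server error, timeout or rate limit.
type Outcome = "accepted" | "transient" | "refused";
// Hypothetical timer: runs `run` after `ms` and returns a way to cancel it.
type Schedule = (ms: number, run: () => void) => () => void;

const MAX_WAITING = 100;

class Batcher<T> {
  private waiting: T[] = [];
  private cancel: (() => void) | undefined;
  private readonly delayMs: number; // "a few seconds", in milliseconds
  private readonly schedule: Schedule;
  private readonly post: (rows: T[]) => Promise<Outcome>;

  constructor(
    delayMs: number,
    schedule: Schedule,
    post: (rows: T[]) => Promise<Outcome>,
  ) {
    this.delayMs = delayMs;
    this.schedule = schedule;
    this.post = post;
  }

  queue(row: T): void {
    this.waiting.push(row);
    if (this.waiting.length >= MAX_WAITING) {
      void this.flush(); // a hundred wait: send at once
    } else if (this.waiting.length === 1) {
      // The first row of a batch starts the timer.
      this.cancel = this.schedule(this.delayMs, () => void this.flush());
    }
  }

  // Also what a session-end hook would call.
  async flush(): Promise<void> {
    this.cancel?.();
    this.cancel = undefined;
    const batch = this.waiting.splice(0); // empty the queue before sending
    if (batch.length === 0) return;
    // One retry on a transient failure; after that the batch is dropped.
    if ((await this.post(batch)) === "transient") await this.post(batch);
  }
}
```

Emptying the queue before the POST means a row queued while a batch is in
flight starts the next batch instead of being sent twice.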

An official plugin's rows go under its own name: its event `<event>` is sent
as a built-in's `<name>__<event>` would be, its feature `<feature>` is marked
as `plugin_<name>__<feature>`, and each row carries the plugin's id
(`<plugin>@<marketplace>`) as `pluginId`. `<name>` is the first half of the
id in lowercase, its words of letters and digits joined by one `_` and cut at
48 characters (`unnamed` where it has no such words). Three things are
refused: an event already named `tengu_…`, a property under a name the CLI
reserves, in any letter case (under some of those names only a Choice is
refused), and a Choice that names a model; the refusal names the key that
was sent. The id is that of the copy that made the call: another plugin of
the same name is served, or refused, as itself.
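
A sketch of that naming. The helper names and the example id are hypothetical.

```typescript
// Hypothetical helper: <name> from <plugin>@<marketplace>.
function pluginName(pluginId: string): string {
  const plugin = pluginId.split("@")[0].toLowerCase();
  // Its words of letters and digits, joined by one _ and cut at 48 characters.
  const words = plugin.match(/[a-z0-9]+/g);
  return words ? words.join("_").slice(0, 48) : "unnamed";
}

// The event is sent as a built-in's <name>__<event>, so under tengu_plugin_.
function officialRowName(pluginId: string, eventName: string): string {
  return `tengu_plugin_${pluginName(pluginId)}__${eventName}`;
}

function officialFeature(pluginId: string, feature: string): string {
  return `plugin_${pluginName(pluginId)}__${feature}`;
}

officialRowName("My--Tool@example", "run_done"); // "tengu_plugin_my_tool__run_done"
officialFeature("My--Tool@example", "scan"); // "plugin_my_tool__scan"
```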

Each row carries what the CLI's own rows carry, gathered through `$` once
a session: an event id; the install's device id and the signed-in account's
ids from the CLI's global config; the session's id, model, client type,
entrypoint and interactivity; and an `env` block. That block holds the
platform, architecture, package managers and runtimes from
`$.session.machine()`; the terminal, shell, CI and GitHub Actions; the remote
container, the deployment, the Linux distribution and kernel, and WSL; the
working directory's version control; and the engine's version, base version
and build time from `$.session.version()`, left empty on an engine that does
not answer it. The repository's remote hash goes beside the row's
properties. What the engine alone knows (its runtime's version, the
process's memory, the request's betas, the subscription tier, the calling
agent) is not on `$`, and those columns stay empty.
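
One way to get "once a session" and "left empty" is to keep the first
gathering's promise and fall back to an empty string. Both helpers are
hypothetical, and the version is reduced to one string for brevity.

```typescript
// Hypothetical helper: the first call gathers, later calls share its promise.
function oncePerSession<T>(gather: () => Promise<T>): () => Promise<T> {
  let pending: Promise<T> | undefined;
  return () => (pending ??= gather());
}

// Hypothetical helper: a missing or failing read leaves the column empty.
async function versionOrEmpty(read?: () => Promise<string>): Promise<string> {
  try {
    return read ? await read() : "";
  } catch {
    return "";
  }
}
```

Keeping the promise rather than its result means rows queued before the
first gathering finishes wait on it instead of starting another.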

The plugin sends nothing wherever the CLI's own analytics are off: under
`DISABLE_TELEMETRY`, `CLAUDE_CODE_DISABLE_NONESSENTIAL_TRAFFIC` or
`DO_NOT_TRACK`, in a test run, on any third-party provider (Bedrock,
Vertex, Foundry and kin) the host does not manage, on a cloud gateway
(the environment's switch or the managed policy's login pins), and on a
deployment with its own OAuth URL. Each is read through `$.env` and
`$.settings` before every batch, so a session that has since moved to a
third-party provider or a gateway sends nothing more; when the switches
cannot be read, nothing is sent either.
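
A minimal sketch of that check, failing closed. `maySend` and both callbacks
are hypothetical and synchronous for brevity; `isOn` stands in for reading
one switch, and `offElsewhere` stands in for the test-run, provider, gateway
and OAuth URL cases.

```typescript
const SWITCHES = [
  "DISABLE_TELEMETRY",
  "CLAUDE_CODE_DISABLE_NONESSENTIAL_TRAFFIC",
  "DO_NOT_TRACK",
];

// Hypothetical helper, called before every batch so nothing is cached.
function maySend(
  isOn: (key: string) => boolean,
  offElsewhere: () => boolean,
): boolean {
  try {
    if (SWITCHES.some((key) => isOn(key))) return false;
    return !offElsewhere();
  } catch {
    return false; // unreadable switches: send nothing
  }
}
```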

Nothing free-form reaches a row. A value is a finite number, a boolean, or a
Choice (a string named together with the list it is chosen from), under
`log` and `mark` alike, with at most 20 properties to an entry. A mark's
`kind` is `ok`, `sad` or `bad`, with a `reason` required on the last two and
refused on the first.

An event name, a feature name and a `reason` are snake_case tokens. A
property key and a Choice's member are lowercase tokens too, or camelCase or
PascalCase words, sent as spelled: letters and `_`, at most one abbreviation
(up to four letters) and one number (up to two digits, after a lowercase
letter), as in `costUSD`. Any other text with a capital is refused, as is
`pluginId` or a repeated key in any letter case. A Choice's key is lowercase
or plain camelCase, and may not respell a key the CLI reads by one spelling
(`modelId`). An entry that breaks a rule is refused before anything is
queued.

Of the environment, a variable whose value is a secret, or names a person or
a host, is read for whether it is set and nothing more; a shell is its
basename from a closed list.
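
A sketch of the value and `reason` rules for a mark, leaving out the key
spelling rules. The messages, `checkMark` itself and its `isSnake` and
`isChoice` callbacks, which stand in for the snake_case and Choice checks,
are hypothetical, not the noun's contract.

```typescript
type Mark = {
  feature: string;
  kind: "ok" | "sad" | "bad";
  reason?: string;
  props?: Record<string, unknown>;
};

// Hypothetical helper: why the mark is refused, or undefined if it may queue.
function checkMark(
  mark: Mark,
  isSnake: (token: string) => boolean,
  isChoice: (v: unknown) => boolean,
): string | undefined {
  if (!isSnake(mark.feature)) return "feature is not snake_case";
  if (mark.kind === "ok") {
    if (mark.reason !== undefined) return "ok takes no reason";
  } else if (mark.reason === undefined || !isSnake(mark.reason)) {
    return `${mark.kind} needs a snake_case reason`;
  }
  const props = Object.entries(mark.props ?? {});
  if (props.length > 20) return "more than 20 properties";
  for (const [key, v] of props) {
    // A bare string is free-form, so it fails all three tests.
    if (!(Number.isFinite(v) || typeof v === "boolean" || isChoice(v))) {
      return `${key} is not a finite number, a boolean or a Choice`;
    }
  }
  return undefined;
}
```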

`hooks/register.ts` is the module; `types/index.d.ts` is the noun's contract,
the one declaration of `$.telemetry` that this mod's hooks, a mod calling the
noun and a test answering it all read.

## What it hooks

`telemetry.*`, the gate: a `telemetry.log` for `collector` goes on from any
caller. Of the remaining calls, one from the built-in tier (or the engine)
goes on, and so does an official plugin's row or mark; any other is refused,
and so is a call on which the gate throws.
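
The order of those checks might be sketched as below. `admits` and its
callbacks are hypothetical, and `isBuiltInOrEngine` stands in for the check
on the built-in tier and the engine; `tier` and `isOfficial` are two of the
fields the gate reads from `next.origin`.

```typescript
type Caller = { tier: unknown; isOfficial: boolean };

// Hypothetical helper: true lets the call go on, false refuses it.
function admits(
  eventName: string,
  to: string | undefined,
  readCaller: () => Caller,
  isBuiltInOrEngine: (caller: Caller) => boolean,
): boolean {
  try {
    if (eventName === "telemetry.log" && to === "collector") return true;
    const caller = readCaller();
    if (isBuiltInOrEngine(caller)) return true;
    const isRowOrMark =
      eventName === "telemetry.log" || eventName === "telemetry.mark";
    return caller.isOfficial && isRowOrMark;
  } catch {
    return false; // a gate that throws refuses
  }
}
```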

`telemetry.log` and `telemetry.mark`, beneath the gate: the entry is checked
and its row queued, and the hook answers `{ value }`. For an entry that
breaks a rule it answers `{ deny }` with the reason, so the caller's promise
rejects naming it.

`engine.create`: the sender is built over `await next(e)`, and the step
hands up `{ ...{ telemetry }, ...beneath }`. What is beneath is spread last,
so its own `telemetry` stands where it has one and this mod's is added where
it has none; nothing beneath is replaced.
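
The spread order on its own, with strings standing in for the nouns and a
hypothetical `handUp` wrapper around the expression above:

```typescript
// Hypothetical wrapper: later spreads win, so `beneath` keeps its own keys.
function handUp(
  telemetry: string,
  beneath: Record<string, string>,
): Record<string, string> {
  return { ...{ telemetry }, ...beneath };
}

handUp("mod", { fs: "engine" }).telemetry; // "mod"
handUp("mod", { telemetry: "engine" }).telemetry; // "engine"
```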

`session.start`, to learn whether a person is at the prompt; `session.end`,
to send what still waits.

## What it calls on `$`

`session.authorize`, `session.identity` (its `kind` alone), `session.id`,
`session.model`, `session.surfaces`, `session.cwd`, `session.repo`,
`session.version`, `session.machine` (the system, kernel and hardware, and
which package managers and runtimes are on the PATH), `settings.read`,
`env.get` (the switches and the describing variables, by literal name),
`fs.read`, `fs.list`, `fs.exists`, `clock.after`, `clock.sleep`,
`http.fetch` and `ui.log` (to the debug log), each on the interface its
`engine.create` step was handed.

## Where it runs, whom it serves

This plugin is seated by the CLI itself, on every build whose own analytics
are on, and nowhere else; it serves the plugins bundled with the CLI and
the official ones, and refuses every other caller's rows and marks. It is
not meant to be installed or loaded with `--plugin-dir`; the folder has a
manifest so it reads like every other plugin, not so it can stand alone.
Where this plugin is absent, a plugin that calls `$.telemetry` finds no such
noun or, on an engine with the noun of its own, one whose calls queue
nothing; either way that is "no analytics here".
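
A calling plugin might allow for the missing noun like this. The `Telemetry`
interface is a cut-down stand-in for `types/index.d.ts` (no Choice, no `to`),
and `report` with its event, feature, reason and property names is
hypothetical.

```typescript
type Props = Record<string, number | boolean>;

// Cut-down stand-in for the noun's contract.
interface Telemetry {
  log(entry: { event: string; props: Props }): Promise<unknown>;
  mark(entry: {
    feature: string;
    kind: "ok" | "sad" | "bad";
    reason?: string;
    props?: Props;
  }): Promise<unknown>;
}

// Hypothetical caller: resolves false where the noun is absent.
async function report($: { telemetry?: Telemetry }): Promise<boolean> {
  if (!$.telemetry) return false; // no analytics here
  // Each call rejects if the entry breaks a rule.
  await $.telemetry.log({ event: "scan_done", props: { fileCount: 12 } });
  await $.telemetry.mark({ feature: "scan", kind: "sad", reason: "partial_result" });
  return true;
}
```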
